# Connectors

## How tool references work

Plugin files use `~~category` as a placeholder for whichever tool the user has connected in that category. For example, `~~project tracker` might mean Asana, Linear, Jira, or any other project tracker with an MCP server.
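
One way to picture the placeholder convention is as a lookup from category to connected tool. The minimal sketch below assumes plain text substitution purely for illustration, and the real resolution mechanism may differ. The `resolve_placeholders` function, the `connected` mapping, and the sample step are hypothetical.

```python
import re


def resolve_placeholders(text: str, connected: dict[str, str]) -> str:
    """Hypothetical helper: replace each ~~category with its connected tool."""
    if not connected:
        return text
    # Category names can contain spaces ("project tracker"), so match against
    # the known names, trying longer names first.
    names = sorted(connected, key=len, reverse=True)
    pattern = re.compile("~~(" + "|".join(map(re.escape, names)) + r")\b")
    # Placeholders with no connected tool do not match and are left unchanged.
    return pattern.sub(lambda match: connected[match.group(1)], text)


# Hypothetical workflow step and user setup.
step = "Create a task in ~~project tracker and post the link to ~~chat."
connected = {"project tracker": "Linear", "chat": "Slack"}

print(resolve_placeholders(step, connected))
# Create a task in Linear and post the link to Slack.
```

Changing `connected["project tracker"]` to `"Asana"` retargets the same step without editing its text.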

Plugins are **tool-agnostic**: they describe workflows in terms of categories (chat, project tracker, knowledge base, etc.) rather than specific products. The `.mcp.json` file pre-configures a default set of MCP servers, but any MCP server in the same category works.
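
As a rough sketch of what switching tools could look like, the example below replaces one project tracker entry with another in a `.mcp.json`-style config. The `mcpServers` layout, the `type` and `url` fields, the server names, the `example.com` URLs, and the `swap_server` helper are all assumptions; check the plugin's actual `.mcp.json` for the real shape.

```python
import json

# Assumed config layout with placeholder URLs, not this plugin's real file.
mcp_json = """
{
  "mcpServers": {
    "slack": {"type": "http", "url": "https://slack.example.com/mcp"},
    "asana": {"type": "http", "url": "https://asana.example.com/mcp"}
  }
}
"""


def swap_server(config: dict, old: str, new: str, entry: dict) -> dict:
    """Hypothetical helper: return a copy of config with `old` replaced by `new`."""
    servers = {
        name: spec for name, spec in config["mcpServers"].items() if name != old
    }
    servers[new] = entry
    # Build a new top-level dict so the original config is not modified.
    return {**config, "mcpServers": servers}


config = json.loads(mcp_json)
updated = swap_server(
    config,
    old="asana",
    new="wrike",
    entry={"type": "http", "url": "https://wrike.example.com/mcp"},
)

print(sorted(updated["mcpServers"]))  # ['slack', 'wrike']
```

Only the config changes here: plugin files that refer to `~~project tracker` stay as written.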

## Connectors for this plugin

| Category | Placeholder | Included servers | Other options |
|----------|-------------|-----------------|---------------|
| Chat | `~~chat` | Slack | Microsoft Teams, Discord |
| Email | `~~email` | Microsoft 365 | — |
| Calendar | `~~calendar` | Microsoft 365 | — |
| Knowledge base | `~~knowledge base` | Notion | Confluence, Guru, Coda |
| Project tracker | `~~project tracker` | Asana, Linear, Atlassian (Jira/Confluence), monday.com, ClickUp | Shortcut, Basecamp, Wrike |
| Office suite | `~~office suite` | Microsoft 365 | — |
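
The table can also be read as a coverage check: a category is covered once at least one of its servers is connected. The sketch below copies the placeholders and tool names from the table; the `CONNECTORS` structure and the `uncovered` helper are hypothetical, and it only knows about the tools listed here.

```python
# Hypothetical structure: placeholder -> included servers plus other options.
CONNECTORS: dict[str, set[str]] = {
    "~~chat": {"Slack", "Microsoft Teams", "Discord"},
    "~~email": {"Microsoft 365"},
    "~~calendar": {"Microsoft 365"},
    "~~knowledge base": {"Notion", "Confluence", "Guru", "Coda"},
    "~~project tracker": {
        "Asana", "Linear", "Atlassian (Jira/Confluence)", "monday.com",
        "ClickUp", "Shortcut", "Basecamp", "Wrike",
    },
    "~~office suite": {"Microsoft 365"},
}


def uncovered(connected: set[str]) -> list[str]:
    """Hypothetical helper: list placeholders with no connected tool, in table order."""
    return [
        placeholder
        for placeholder, tools in CONNECTORS.items()
        if tools.isdisjoint(connected)
    ]


print(uncovered({"Slack", "Microsoft 365"}))
# ['~~knowledge base', '~~project tracker']
```

A single server can fill several categories: Microsoft 365 alone covers email, calendar, and office suite.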
