# Productivity Plugin

A productivity plugin designed primarily for [Cowork](https://claude.com/product/cowork), Anthropic's agentic desktop application, though it also works in Claude Code. It provides task management, workplace memory, and a visual dashboard. Claude learns your people, projects, and terminology so it can act like a colleague, not a chatbot.

## Installation

```
claude plugin marketplace add anthropics/knowledge-work-plugins
claude plugin install productivity@knowledge-work-plugins
```

## What It Does

This plugin gives Claude a persistent understanding of your work:

- **Task management**: A markdown task list (`TASKS.md`) that Claude reads, writes, and works from. Add tasks in plain language, and Claude tracks their status, triages stale items, and syncs with external tools.
- **Workplace memory**: A two-tier memory system that teaches Claude your shorthand, people, projects, and terminology. Say "ask todd to do the PSR for oracle" and Claude knows which person, which report, and which deal you mean.
- **Visual dashboard**: A local HTML file that gives you a board view of your tasks and a live view of what Claude knows about your workplace. Edit from the board or the file; the two stay in sync.
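
One way to picture how a markdown file and a board can stay in sync is to treat the file as the single source of truth. Here is a minimal sketch. `TASKS.md` uses `## ` headings for its sections (Active, Waiting On, Someday, Done), a `- [ ] **Task title** - context` line per open task, and `- [x] ~~Task~~ (date)` for a completed task, which moves to Done. Both function names are hypothetical, not the plugin's actual code.

```python
import re

# One checkbox item per task, grouped under "## " headings.
TASK = re.compile(r"^- \[( |x)\] (?:\*\*|~~)(.+?)(?:\*\*|~~)")


def parse_board(markdown: str) -> dict[str, list[tuple[str, bool]]]:
    """Hypothetical helper. File to board: group (title, done) pairs by heading."""
    board: dict[str, list[tuple[str, bool]]] = {}
    column = None
    for line in markdown.splitlines():
        if line.startswith("## "):
            column = line[3:].strip()
            board.setdefault(column, [])
        elif column and (match := TASK.match(line)):
            board[column].append((match[2], match[1] == "x"))
    return board


def mark_done(markdown: str, title: str, date: str) -> str:
    """Hypothetical helper. Board to file: tick, strike through and date the task, then move it to Done."""
    lines = markdown.splitlines()
    kept = [line for line in lines if not line.startswith(f"- [ ] **{title}**")]
    if len(kept) < len(lines):
        kept.insert(kept.index("## Done") + 1, f"- [x] ~~{title}~~ ({date})")
    return "\n".join(kept) + "\n"


tasks_md = (
    "# Tasks\n## Active\n"
    "- [ ] **Review budget proposal** - for Sarah, due Friday\n"
    "- [ ] **Draft Q2 roadmap**\n"
    "## Waiting On\n## Someday\n## Done\n"
)
updated = mark_done(tasks_md, "Review budget proposal", "2026-03-13")
print(parse_board(updated))
# {'Active': [('Draft Q2 roadmap', False)], 'Waiting On': [], 'Someday': [], 'Done': [('Review budget proposal', True)]}
```

In this sketch every board action rewrites the text and the board is re-parsed from it, so there is no second copy to drift out of date.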

## Commands

| Command | What it does |
|---------|--------------|
| `/start` | Initialize tasks and memory, then open the dashboard |
| `/update` | Triage stale items, check memory for gaps, and sync from external tools if any are connected |
| `/update --comprehensive` | Scan email, calendar, and chat in depth, flag missed todos, and suggest new memories |
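
To make the "triage stale items" step of `/update` concrete, here is a rough sketch that treats an open task as stale once it has been in Active for 30+ days. `/update` also flags tasks with due dates in the past and tasks with no context (no person, no project), which this sketch leaves out. The `active_since` field, the sample dates, and `find_stale` are hypothetical.

```python
from dataclasses import dataclass
from datetime import date, timedelta

STALE_AFTER = timedelta(days=30)  # in Active for 30+ days


@dataclass
class Task:
    """Hypothetical task record."""
    title: str
    active_since: date  # date the task entered Active
    done: bool = False


def find_stale(tasks: list[Task], today: date) -> list[Task]:
    """Hypothetical helper: return open tasks in Active for 30+ days, oldest first."""
    stale = [t for t in tasks if not t.done and today - t.active_since >= STALE_AFTER]
    return sorted(stale, key=lambda t: t.active_since)


# Made-up sample data.
tasks = [
    Task("Follow up on API spec", date(2025, 2, 10)),
    Task("Draft Q2 roadmap", date(2025, 3, 18)),
    Task("Send meeting notes", date(2025, 2, 1), done=True),
]
print([t.title for t in find_stale(tasks, today=date(2025, 3, 20))])
# ['Follow up on API spec']
```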

## Skills

| Skill | Description |
|-------|-------------|
| `memory-management` | Two-tier memory system: `CLAUDE.md` for working memory, the `memory/` directory for deep storage |
| `task-management` | Markdown-based task tracking using a shared `TASKS.md` file |
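
A two-tier store like `memory-management` suggests a natural lookup order: check working memory first, then fall back to deep storage. The sketch below follows the first two steps of the skill's order, `CLAUDE.md` and then `memory/glossary.md`, where entries are written as markdown table rows. `lookup` is hypothetical.

```python
import tempfile
from pathlib import Path
from typing import Optional


def lookup(term: str, root: Path) -> Optional[str]:
    """Hypothetical helper: search CLAUDE.md first, then memory/glossary.md."""
    tiers = [root / "CLAUDE.md", root / "memory" / "glossary.md"]
    for path in tiers:
        if not path.is_file():
            continue
        for line in path.read_text(encoding="utf-8").splitlines():
            if not line.startswith("|"):
                continue
            cells = [cell.strip().strip("*") for cell in line.strip().strip("|").split("|")]
            if len(cells) > 1 and cells[0].lower() == term.lower():
                return cells[1]  # first match wins
    return None  # not found in either tier: a memory gap


# Build a throwaway workspace to try the lookup.
root = Path(tempfile.mkdtemp())
(root / "memory").mkdir()
(root / "CLAUDE.md").write_text(
    "| Who | Role |\n|-----|------|\n| **Todd** | Todd Martinez, Finance lead |\n",
    encoding="utf-8",
)
(root / "memory" / "glossary.md").write_text(
    "| Term | Meaning | Context |\n|------|---------|---------|\n"
    "| PSR | Pipeline Status Report | Weekly sales doc |\n",
    encoding="utf-8",
)

print(lookup("todd", root))  # Todd Martinez, Finance lead
print(lookup("psr", root))   # Pipeline Status Report
```

Searching the working tier first lets frequently used terms resolve from one small file while the long tail lives in `memory/`.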

## Example Workflows

### Getting Started

```
You: /start

Claude: [Creates TASKS.md, CLAUDE.md, memory/ directory, and dashboard.html]
        [Opens the dashboard in your browser]
        [Asks about your role, team, and current priorities to seed memory]
```
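
If you want to confirm that setup finished, a small check like this one lists anything `/start` should have created but did not. It is a sketch that assumes all four items land in the same folder and that you run it from there; `missing_items` is a hypothetical helper, not part of the plugin.

```python
from pathlib import Path

# The four items /start creates, each paired with the check that fits it.
EXPECTED = {
    "TASKS.md": Path.is_file,
    "CLAUDE.md": Path.is_file,
    "memory": Path.is_dir,
    "dashboard.html": Path.is_file,
}


def missing_items(root: Path) -> list[str]:
    """Hypothetical helper: return the expected names not present under root."""
    return [name for name, check in EXPECTED.items() if not check(root / name)]


# Assumption: the current directory is where /start was run.
print(missing_items(Path.cwd()))
```

An empty list means everything is in place.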

### Adding Tasks Naturally

```
You: I need to review the budget proposal for Sarah by Friday,
     draft the Q2 roadmap after syncing with Greg, and follow up
     on the API spec from the Platform team

Claude: [Adds all three tasks to TASKS.md with context]
        [Dashboard updates automatically]
```

### Morning Sync

```
You: /update --comprehensive

Claude: [Scans email, calendar, and chat for new action items]
        [Flags: "Budget proposal review is due tomorrow — still open"]
        [Suggests: "New person mentioned in 3 threads: Jamie Park,
         Design Lead — add to memory?"]
        [Updates stale tasks and fills memory gaps]
```
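
The "add to memory?" suggestion above can be approximated by counting how many distinct threads mention someone who is not yet in memory. This is a minimal sketch, assuming names have already been extracted from each thread. The three-thread cutoff, the thread IDs, and `suggest_people` are hypothetical.

```python
from collections import Counter


def suggest_people(
    threads: dict[str, list[str]], known: set[str], min_threads: int = 3
) -> list[str]:
    """Hypothetical helper: unknown names seen in at least min_threads threads."""
    # set() counts a name once per thread, however often it is repeated there.
    counts = Counter(name for names in threads.values() for name in set(names))
    return sorted(n for n, c in counts.items() if c >= min_threads and n not in known)


# Made-up thread IDs mapped to the names mentioned in each.
threads = {
    "thread-1": ["Jamie Park", "Sarah"],
    "thread-2": ["Jamie Park", "Jamie Park", "Sarah", "Greg"],
    "thread-3": ["Jamie Park", "Sarah"],
}
print(suggest_people(threads, known={"Sarah"}))  # ['Jamie Park']
```

Counting threads rather than raw mentions keeps one long conversation from triggering a suggestion on its own.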

### Workplace Shorthand

Once memory is populated, Claude decodes your shorthand instantly:

```
You: ask todd to do the PSR for oracle

Claude: "Ask Todd Martinez (Finance lead) to prepare the Pipeline
         Status Report for the Oracle Systems deal ($2.3M, closing Q2)"
```

No clarifying questions. No round trips.
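
A plain glossary substitution shows what the stored memory contributes. In this sketch the entries come from the example above, while the dictionary layout and `expand` are hypothetical stand-ins.

```python
import re

# Assumption: memory reduced to a lowercase shorthand-to-meaning map.
GLOSSARY = {
    "todd": "Todd Martinez (Finance lead)",
    "psr": "Pipeline Status Report",
    "oracle": "the Oracle Systems deal ($2.3M, closing Q2)",
}


def expand(text: str, glossary: dict[str, str]) -> str:
    """Hypothetical helper: swap whole words found in the glossary, ignoring case."""
    return re.sub(r"\w+", lambda m: glossary.get(m[0].lower(), m[0]), text)


print(expand("ask todd to do the PSR for oracle", GLOSSARY))
# ask Todd Martinez (Finance lead) to do the Pipeline Status Report for the Oracle Systems deal ($2.3M, closing Q2)
```

Words with no entry pass through unchanged, so the result is only as complete as the memory behind it.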

## Data Sources

> If you see unfamiliar placeholders or need to check which tools are connected, see [CONNECTORS.md](CONNECTORS.md).

Connect your communication and project management tools so Claude can scan messages, discover action items, and sync tasks. Without them, you manage tasks and memory manually.

**Included MCP connections:**
- Chat (Slack) for team context and message scanning
- Email and calendar (Microsoft 365) for action item discovery
- Knowledge base (Notion) for reference documents
- Project tracker (Asana, Linear, Atlassian, monday.com, ClickUp) for task syncing
- Office suite (Microsoft 365) for documents

**Additional options:**
- See [CONNECTORS.md](CONNECTORS.md) for alternative tools in each category
